3 min read

Building for the next threat landscape

Perimeter-based cybersecurity defenses can't keep up with modern threats, and the threats themselves are accelerating. Frontier AI models are compressing the time between a vulnerability and a working exploit from months to hours, at a marginal cost measured in dollars. Defenders who adopt these tools find and fix bugs faster; attackers who adopt them, or who simply wait for defenders' patches and reverse-engineer them into exploits, move faster too. This is not a future concern: models can already find serious vulnerabilities that traditional tooling and human reviewers have missed for years.

This speed-up matters in two ways for any organization deploying agents. First, the infrastructure your agents run on is as exposed to AI-accelerated offense as the rest of your estate. Second, the agents themselves have the autonomy to interpret goals, select tools, and execute multi-step operations. Traditional access controls won't prevent agents from misusing legitimate permissions, and monitoring needs to account for attacks designed to succeed through persistence rather than exploitation.
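
To make that gap concrete, here is a minimal sketch, assuming a simple sliding-window counter as one possible way to watch for persistence. Every request passes the static permission check, and only the cumulative pattern raises an alert. The names (`PERMISSIONS`, `PersistenceMonitor`, `support-agent`, `read_record`) and the thresholds are hypothetical, chosen only for illustration.

```python
from collections import defaultdict, deque

# Hypothetical static access control: the agent legitimately holds this permission.
PERMISSIONS = {"support-agent": {"read_record"}}


def is_permitted(agent_id: str, action: str) -> bool:
    """Judge one request in isolation, with no memory of earlier requests."""
    return action in PERMISSIONS.get(agent_id, set())


class PersistenceMonitor:
    """Hypothetical monitor that counts repeated actions in a sliding time window."""

    def __init__(self, window_s: float, max_events: int) -> None:
        self.window_s = window_s      # window length in seconds (must be > 0)
        self.max_events = max_events  # events tolerated within one window
        self._events = defaultdict(deque)

    def record(self, agent_id: str, action: str, now: float) -> bool:
        """Record an event and return True if the window's limit is exceeded."""
        timestamps = self._events[(agent_id, action)]
        timestamps.append(now)
        # Drop events that have aged out of the window.
        while timestamps[0] <= now - self.window_s:
            timestamps.popleft()
        return len(timestamps) > self.max_events


# Assumed thresholds: at most 50 reads per hour. The agent reads once a minute.
monitor = PersistenceMonitor(window_s=3600.0, max_events=50)
permitted = [is_permitted("support-agent", "read_record") for _ in range(55)]
alerts = [
    monitor.record("support-agent", "read_record", now=minute * 60.0)
    for minute in range(55)
]

print(all(permitted))      # → True
print(alerts.index(True))  # → 50 (the 51st read trips the alert)
```

A single window is easy to evade by pacing requests just under the limit, so a real deployment would likely combine several window lengths with other signals.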

The organizations best positioned for this shift will not necessarily be the ones with the most advanced AI. They will be the ones whose fundamentals are strong enough that AI-assisted scanning finds fewer bugs in the first place, and whose agent deployments were architected from day one to assume breach.

In this guide, we'll show how to apply Zero Trust to agentic deployments while addressing current threat vectors. We'll cover how to:

  1. Establish secure foundational capabilities through a tiered framework
  2. Identify trending threats and pair them with practical mitigation strategies
  3. Build an implementation workflow for deploying agents securely
  4. Run defensive operations at the speed autonomous threats demand

For regulated industries, including healthcare, finance, and government, this framework verifies agent actions, grants minimum necessary permissions, and contains damage when compromise occurs.
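
Those three properties can be pictured as a small deny-by-default gate in front of every tool call. This is a rough sketch rather than the framework's implementation: it assumes the agent's identity has already been authenticated upstream, and every name in it (`Grant`, `PolicyGate`, `billing-agent`, the tools and resources) is hypothetical.

```python
from dataclasses import dataclass


@dataclass(frozen=True)
class Grant:
    """Hypothetical least-privilege grant: one agent, one tool, one resource, time-boxed."""
    agent_id: str
    tool: str
    resource: str
    expires_at: float


class PolicyGate:
    """Hypothetical gate. Assumes agent_id was authenticated before the call."""

    def __init__(self, grants: list) -> None:
        self._grants = list(grants)
        self._quarantined = set()
        self.audit_log = []

    def authorize(self, agent_id: str, tool: str, resource: str, now: float) -> bool:
        """Verify a single action; anything without a live, exact-match grant is denied."""
        allowed = agent_id not in self._quarantined and any(
            (g.agent_id, g.tool, g.resource) == (agent_id, tool, resource)
            and now < g.expires_at
            for g in self._grants
        )
        # Log denials as well as approvals so both can be reviewed later.
        self.audit_log.append((now, agent_id, tool, resource, allowed))
        return allowed

    def quarantine(self, agent_id: str) -> None:
        """Contain a suspected compromise by denying all further actions from this agent."""
        self._quarantined.add(agent_id)


gate = PolicyGate([Grant("billing-agent", "read", "invoices", expires_at=100.0)])

print(gate.authorize("billing-agent", "read", "invoices", now=10.0))   # → True
print(gate.authorize("billing-agent", "write", "invoices", now=11.0))  # → False
gate.quarantine("billing-agent")
print(gate.authorize("billing-agent", "read", "invoices", now=12.0))   # → False
```

Because the decision is made per action rather than once per session, an expired grant or a quarantine takes effect on the very next call.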

If you're a CISO or security leader, Parts I and II give you the threat landscape and compliance context you need, while Parts III, IV, and V are implementation guidance for your architects and engineers.

We hope you find these patterns and best practices useful in your own organization. This guide reflects Anthropic's current thinking on agent security architecture; it's offered as a framework for your own evaluation, not as legal, compliance, or security assurance for any particular environment.