6 min read

Defensive operations at the speed of autonomous threats

Securing the agents you deploy is half the work. The other half is running security operations fast enough to contend with attackers who are themselves AI-accelerated. When exploits appear within hours of a patch, response processes that take days are too slow. Agentic adversaries might attack hundreds or thousands of systems in the time required for a human to review a single alert.

The case for autonomous defense

Traditional security operations assume that humans analyze alerts and decide on responses. That model breaks down when attackers can probe defenses, adapt techniques, and exfiltrate data faster than analysts can respond. The answer is not to remove humans from the loop, but to move them off the bookkeeping and onto the decisions. Automate evidence collection, enrichment, correlation, and documentation. Keep humans on containment calls, disclosure calls, and customer-comms calls. Human decision speed during an incident should never be rate-limited by evidence collection or write-ups.

Put a model at the front of your alert queue

Every inbound alert should get an automated first-pass investigation before a human sees it. A triage agent with read-only access to your SIEM and a well-scoped set of query tools can direct analyst attention to the alerts that most need human judgment.
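
A rough sketch of what "read-only and well-scoped" can mean in practice, assuming an in-memory SQLite database as a stand-in for the SIEM. The table, tool names, and sample rows are hypothetical; a real deployment would lean on the SIEM's own read-only roles.

```python
import sqlite3

# Assumption: SQLite stands in for the SIEM; schema and rows are hypothetical.
db = sqlite3.connect(":memory:")
db.execute("CREATE TABLE events (host TEXT, account TEXT, activity TEXT)")
db.executemany(
    "INSERT INTO events VALUES (?, ?, ?)",
    [
        ("web-01", "svc-agent", "login"),
        ("web-01", "svc-agent", "token_request"),
        ("db-02", "svc-agent", "login"),
    ],
)
db.commit()

# From here on, the connection rejects any statement that modifies data.
db.execute("PRAGMA query_only = ON")

# The agent picks a named tool and one argument; it never writes SQL itself.
TOOLS = {
    "events_for_host": "SELECT account, activity FROM events "
                       "WHERE host = ? ORDER BY rowid LIMIT 100",
    "hosts_for_account": "SELECT DISTINCT host FROM events "
                         "WHERE account = ? ORDER BY host LIMIT 100",
}


def call_tool(name: str, arg: str) -> list[tuple]:
    """Run an allowlisted, parameterized, row-capped query."""
    if name not in TOOLS:
        raise PermissionError(f"tool not allowed: {name}")
    return db.execute(TOOLS[name], (arg,)).fetchall()


print(call_tool("hosts_for_account", "svc-agent"))  # [('db-02',), ('web-01',)]
```

There are two independent limits here: the allowlist narrows what the agent can ask, and the read-only connection narrows what a mistake in the allowlist can damage.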

Practical start: pick one noisy rule with a known high false-positive rate. Wire a frontier model into its alert stream with read-only access to the underlying data, and have it produce a structured disposition for every firing. Measure its agreement with a human reviewer for two weeks. If the agreement rate is acceptable, expand to the next rule. Do not try to automate the whole queue at once.
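
The pilot above can be sketched as a validated disposition format plus a scoring step. The schema, the three verdict labels, the 90% threshold, and the sample alerts are all assumptions for illustration; pick values that match your own risk tolerance.

```python
import json
from dataclasses import dataclass

# Hypothetical verdict vocabulary and disposition schema.
VERDICTS = {"benign", "suspicious", "malicious"}


@dataclass(frozen=True)
class Disposition:
    alert_id: str
    verdict: str
    rationale: str


def parse_disposition(raw: str) -> Disposition:
    """Parse model output, rejecting unexpected fields or verdicts."""
    disposition = Disposition(**json.loads(raw))
    if disposition.verdict not in VERDICTS:
        raise ValueError(f"unknown verdict: {disposition.verdict}")
    return disposition


def evaluate(model: list[Disposition], human: dict[str, str]) -> tuple[float, int]:
    """Return (agreement rate, count of malicious alerts the model called benign)."""
    pairs = [(d.verdict, human[d.alert_id]) for d in model if d.alert_id in human]
    if not pairs:
        raise ValueError("no alerts reviewed by both model and human")
    agreement = sum(m == h for m, h in pairs) / len(pairs)
    missed = sum(m == "benign" and h == "malicious" for m, h in pairs)
    return agreement, missed


def ready_to_expand(agreement: float, missed: int, threshold: float = 0.9) -> bool:
    # Assumed bar: high agreement and no dangerous misses during the pilot.
    return agreement >= threshold and missed == 0


# Made-up sample data standing in for two weeks of firings.
model_output = [
    parse_disposition(json.dumps({"alert_id": a, "verdict": v, "rationale": "n/a"}))
    for a, v in [("a1", "benign"), ("a2", "benign"), ("a3", "malicious"), ("a4", "benign")]
]
human_labels = {"a1": "benign", "a2": "benign", "a3": "malicious", "a4": "malicious"}

agreement, missed = evaluate(model_output, human_labels)
print(agreement, missed, ready_to_expand(agreement, missed))  # 0.75 1 False
```

Misses are counted separately because raw agreement flatters a noisy rule: if most firings are false positives, a model that always answers "benign" still scores well.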

Agentic security orchestration

Today, Security Orchestration, Automation, and Response (SOAR) platforms enable security teams to integrate and coordinate separate security tools, automate repetitive tasks, and streamline incident and threat response workflows.

The next generation, agentic SOAR, adds the ability to adapt to novel situations. It can act beyond existing playbooks and respond directly to malicious AI-driven attacks within seconds.

Response actions for suspicious traffic or behavior could include automated quarantine or isolation at the network or system level, dynamic access control adjustments at the user or resource level, session termination, and credential revocation. All of them should execute through the identity-based isolation and short-lived-credential infrastructure built in Part III.
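
A minimal sketch of routing those actions through short-lived credentials, using a toy in-memory issuer rather than the infrastructure from Part III. The Grant record, the 60-second lifetime, and the single-use rule are assumptions.

```python
import secrets
import time
from dataclasses import dataclass
from enum import Enum


class Action(Enum):
    ISOLATE_HOST = "isolate_host"
    RESTRICT_ACCESS = "restrict_access"
    TERMINATE_SESSION = "terminate_session"
    REVOKE_CREDENTIAL = "revoke_credential"


@dataclass(frozen=True)
class Grant:
    action: Action
    target: str
    expires_at: float


# Hypothetical issuer state; a real system would use its credential service.
_grants: dict[str, Grant] = {}


def issue(action: Action, target: str, ttl: float = 60.0) -> str:
    """Mint a token valid for one action on one target for ttl seconds (assumed)."""
    token = secrets.token_urlsafe(16)
    _grants[token] = Grant(action, target, time.monotonic() + ttl)
    return token


def execute(token: str, action: Action, target: str) -> str:
    grant = _grants.pop(token, None)  # popping makes every token single-use
    if grant is None or time.monotonic() >= grant.expires_at:
        raise PermissionError("unknown, used, or expired token")
    if (grant.action, grant.target) != (action, target):
        raise PermissionError("token does not cover this action and target")
    return f"{action.value} applied to {target}"  # placeholder for the real call


token = issue(Action.ISOLATE_HOST, "web-01")
result = execute(token, Action.ISOLATE_HOST, "web-01")
print(result)  # isolate_host applied to web-01
```

In this arrangement the responder holds no standing privilege: a stolen token covers at most one action on one target for a short window.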

Map detection coverage against MITRE ATT&CK

MITRE ATT&CK provides a standard vocabulary of attacker techniques that most detection tools already use. Knowing which techniques you can detect, and which you can't, is more useful than a general goal to "improve detection." Prioritize coverage for lateral movement and credential access, the tactics where AI-accelerated attackers will get the most leverage from compromised agent identities.

Atomic Red Team is an open-source library of small, safe tests mapped to ATT&CK techniques. Running a handful and checking which ones your existing logging actually detected is a one-afternoon exercise that produces a concrete coverage map.
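
One possible way to turn that afternoon's notes into a coverage map is sketched here. The technique IDs are real ATT&CK identifiers, but the detected/missed outcomes are made up, and the code assumes you record them by hand after each test rather than calling Atomic Red Team itself.

```python
from collections import defaultdict

# (technique ID, tactic, detected?). The outcomes are hypothetical sample data.
results = [
    ("T1003.001", "credential-access", True),   # LSASS Memory
    ("T1110.001", "credential-access", False),  # Password Guessing
    ("T1021.002", "lateral-movement", False),   # SMB/Windows Admin Shares
    ("T1059.001", "execution", True),           # PowerShell
    ("T1082", "discovery", False),              # System Information Discovery
]

PRIORITY_TACTICS = {"lateral-movement", "credential-access"}


def coverage_by_tactic(rows: list[tuple[str, str, bool]]) -> dict[str, tuple[int, int]]:
    """Map each tactic to (techniques detected, techniques tested)."""
    counts = defaultdict(lambda: [0, 0])
    for _, tactic, detected in rows:
        counts[tactic][0] += int(detected)
        counts[tactic][1] += 1
    return {tactic: (hit, total) for tactic, (hit, total) in counts.items()}


def ranked_gaps(rows: list[tuple[str, str, bool]]) -> list[str]:
    """List undetected techniques, priority tactics first, then by ID."""
    gaps = [(tid, tactic) for tid, tactic, detected in rows if not detected]
    gaps.sort(key=lambda g: (g[1] not in PRIORITY_TACTICS, g[0]))
    return [tid for tid, _ in gaps]


print(coverage_by_tactic(results))
print(ranked_gaps(results))  # ['T1021.002', 'T1110.001', 'T1082']
```

The ranked list doubles as a detection-engineering backlog. A detected test shows coverage of that one procedure, not of every variant of the technique.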

Run a tabletop for five simultaneous incidents, not one

The standard tabletop exercise assumes that one critical CVE with a working exploit lands on a Monday. Run the version where five land in the same week. Intake, triage, and remediation tracking have to scale accordingly; a workflow built around a spreadsheet and a weekly meeting will not keep up. Plan for an order-of-magnitude increase in finding volume and rehearse it before it happens.
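
A back-of-the-envelope sketch can make the scaling problem concrete before the tabletop starts. Every number here (findings per CVE, batch sizes, cadences) is a hypothetical placeholder, and the model assumes all findings arrive at once with nothing new joining the queue.

```python
import math


def days_to_clear(findings: int, batch_size: int, interval_days: int) -> int:
    """Days until the last finding is triaged, with one batch per interval."""
    return math.ceil(findings / batch_size) * interval_days


# Hypothetical inputs: replace with figures from your own tracker.
FINDINGS_PER_CVE = 40
WEEKLY_MEETING = (50, 7)  # 50 findings triaged every 7 days
DAILY_TRIAGE = (60, 1)    # 60 findings triaged every day

table = {
    cves: (
        days_to_clear(cves * FINDINGS_PER_CVE, *WEEKLY_MEETING),
        days_to_clear(cves * FINDINGS_PER_CVE, *DAILY_TRIAGE),
    )
    for cves in (1, 5, 10)
}
print(table)  # {1: (7, 1), 5: (28, 4), 10: (56, 7)}
```

Under these assumed inputs, the weekly meeting looks adequate for one CVE but needs four weeks for five.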

Establish emergency change procedures in advance

A two-week change-approval cycle for production patches is itself a security risk. The same applies to emergency containment actions: taking a service offline, rotating a credential, blocking a network path. Decide in advance who can authorize these, how fast they can be authorized, and what evidence is required. Practice the authorization path so it is not improvised during an incident.
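
Those three advance decisions (who, how fast, what evidence) can be written down as data that is checked the same way in a drill and in a real incident. In this sketch the role names, deadlines, and evidence fields are assumptions.

```python
from dataclasses import dataclass


@dataclass(frozen=True)
class Rule:
    approvers: frozenset[str]  # who can authorize
    deadline_minutes: int      # how fast a decision is due
    evidence: frozenset[str]   # what must accompany the request


# Hypothetical policy: roles, deadlines, and evidence fields are placeholders.
POLICY = {
    "take_service_offline": Rule(
        frozenset({"incident_commander", "service_owner"}), 15,
        frozenset({"alert_id", "impact_summary"})),
    "rotate_credential": Rule(
        frozenset({"incident_commander", "oncall_security"}), 5,
        frozenset({"alert_id"})),
    "block_network_path": Rule(
        frozenset({"incident_commander", "oncall_network"}), 10,
        frozenset({"alert_id", "flow_logs"})),
}


def blockers(action: str, role: str, evidence: set[str]) -> list[str]:
    """Return the reasons a request cannot proceed; empty means authorized."""
    rule = POLICY.get(action)
    if rule is None:
        return ["no emergency procedure for this action"]
    problems = []
    if role not in rule.approvers:
        problems.append(f"{role} cannot authorize {action}")
    problems += [f"missing {item}" for item in sorted(rule.evidence - evidence)]
    return problems


def overdue(action: str, minutes_waiting: int) -> bool:
    """True when the request has outlived its deadline and should escalate."""
    return minutes_waiting > POLICY[action].deadline_minutes


print(blockers("rotate_credential", "oncall_security", {"alert_id"}))  # []
print(blockers("block_network_path", "oncall_network", {"alert_id"}))  # ['missing flow_logs']
```

Listing more than one approver per action keeps a single unreachable person from stalling containment.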

Trust through verification for defensive agents

Agentic SOAR capabilities are powerful, and their blast radius can be significant. The same Zero Trust principles outlined earlier apply to them. Organizations should trust defensive automation no more than they trust any other autonomous system.

Verified integrity provides evidence that agentic SOAR systems have not been compromised. An attacker who compromises a defensive agent inherits its powerful capabilities, so defensive agents should run in hardened environments with strong integrity verification.
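
As a minimal sketch of one form of integrity check, an agent's artifacts can be compared against an authenticated manifest of hashes before it starts. The artifact names are hypothetical, and HMAC with a shared key is used only to keep the example self-contained; asymmetric signatures or platform attestation would likely be a better fit in production.

```python
import hashlib
import hmac
import json
import secrets


def digests(artifacts: dict[str, bytes]) -> dict[str, str]:
    return {name: hashlib.sha256(data).hexdigest() for name, data in artifacts.items()}


def tag_for(manifest: dict[str, str], key: bytes) -> str:
    # Sorted keys give a stable byte representation to authenticate.
    body = json.dumps(manifest, sort_keys=True).encode()
    return hmac.new(key, body, hashlib.sha256).hexdigest()


def verify(artifacts: dict[str, bytes], manifest: dict[str, str], tag: str, key: bytes) -> bool:
    """Check the manifest is authentic, then that the artifacts match it exactly."""
    if not hmac.compare_digest(tag_for(manifest, key), tag):
        return False
    return digests(artifacts) == manifest


# Assumption: the key is held by the build pipeline and launcher, not the agent.
key = secrets.token_bytes(32)

# Hypothetical artifacts that define the agent's behavior.
release = {"system_prompt.txt": b"Triage alerts.", "tools.json": b'["isolate_host"]'}
manifest = digests(release)
tag = tag_for(manifest, key)

tampered = {**release, "tools.json": b'["isolate_host", "export_all_logs"]'}
print(verify(release, manifest, tag, key), verify(tampered, manifest, tag, key))  # True False
```

Prompts and tool definitions are included alongside code because changing either one changes what the agent does.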

Limited blast radius constrains what defensive agents can do. Even trusted defensive systems should operate with least privilege. Automated response capabilities should be scoped to specific actions with clear boundaries.
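
A boundary like this might be expressed along three axes: which actions, which targets, and how many. The sketch assumes a hypothetical Scope object enforced outside the agent; the action names, subnet, and budget are placeholders.

```python
import ipaddress
from dataclasses import dataclass


@dataclass
class Scope:
    """Hypothetical least-privilege boundary for one defensive agent."""
    actions: frozenset[str]          # allowlisted response actions
    network: ipaddress.IPv4Network   # targets must fall inside this range
    budget: int                      # actions left before a human resets it

    def permit(self, action: str, ip: str) -> bool:
        if action not in self.actions:
            return False
        if ipaddress.ip_address(ip) not in self.network:
            return False
        if self.budget <= 0:
            return False
        self.budget -= 1  # only permitted actions consume the budget
        return True


# Placeholder values for illustration.
scope = Scope(frozenset({"isolate_host"}), ipaddress.IPv4Network("10.20.0.0/16"), budget=2)

requests = [
    ("isolate_host", "10.20.1.5"),       # allowed
    ("revoke_credential", "10.20.1.5"),  # action out of scope
    ("isolate_host", "10.99.0.1"),       # target out of scope
    ("isolate_host", "10.20.1.6"),       # allowed
    ("isolate_host", "10.20.1.7"),       # budget exhausted
]
decisions = [scope.permit(action, ip) for action, ip in requests]
print(decisions)  # [True, False, False, True, False]
```

The budget caps the damage when a misled or compromised agent tries to repeat a permitted action across the whole fleet.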

Clear escalation paths ensure humans remain informed and in control. Automated responses should generate alerts for human review. High-impact responses should require human approval even when automated systems recommend them.

The monitoring and audit capabilities described earlier apply to defensive agents as well. Their actions should be logged, traced, and reviewed like any other agent activity. That record provides accountability and the feedback needed to improve defensive capabilities over time.
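
One way to make such a log harder to alter quietly is a hash chain, sketched here as an illustration rather than as the audit design described earlier. The record fields and identifiers are hypothetical.

```python
import hashlib
import json

GENESIS = "0" * 64  # placeholder hash that precedes the first entry


def entry_hash(record: dict, prev: str) -> str:
    body = json.dumps(record, sort_keys=True)
    return hashlib.sha256((prev + body).encode()).hexdigest()


def append(log: list[dict], agent: str, trace_id: str, action: str, target: str) -> None:
    """Add a record whose hash also covers the previous entry's hash."""
    # Hypothetical fields; trace_id ties the action back to its investigation.
    record = {"agent": agent, "trace_id": trace_id, "action": action, "target": target}
    prev = log[-1]["hash"] if log else GENESIS
    log.append({"record": record, "hash": entry_hash(record, prev)})


def chain_intact(log: list[dict]) -> bool:
    """Recompute every hash in order and report whether all of them match."""
    prev = GENESIS
    for entry in log:
        if entry["hash"] != entry_hash(entry["record"], prev):
            return False
        prev = entry["hash"]
    return True


log: list[dict] = []
append(log, "triage-agent", "trace-1", "query_events", "web-01")
append(log, "response-agent", "trace-1", "isolate_host", "web-01")
before = chain_intact(log)

log[0]["record"]["target"] = "db-02"  # simulate an after-the-fact edit
after = chain_intact(log)
print(before, after)  # True False
```

A chain alone cannot reveal a truncated tail or a full rewrite, so the latest hash should also be copied to storage the agent cannot modify.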