From principles to practice

Agents face threats that differ from those facing traditional IT systems. Zero Trust provides the framework to address them.

Verify every agent action, grant the minimum necessary permissions, and contain the damage when compromise occurs. Identity enables attribution and access control. Observability reveals what happened. Behavioral monitoring detects anomalies. Input and output controls stop attacks at the boundaries. Integrity protections enable recovery. Defensive operations move at the speed of the threat.

Skip one capability and attackers exploit the gap.
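
Several of these capabilities can meet at a single checkpoint. Here is a minimal sketch, assuming the agent's identity has already been authenticated upstream. The ActionGate class, the (action, resource) grant format, the agent name, and the three-denial threshold are hypothetical and not part of the framework. The denial counter is a deliberately crude stand-in for behavioral monitoring.

```python
from collections import Counter
from dataclasses import dataclass, field


@dataclass
class ActionGate:
    """Hypothetical deny-by-default checkpoint for agent actions."""

    # Assumption: grants are (action, resource) pairs keyed by agent identity.
    grants: dict[str, set[tuple[str, str]]]
    # Assumption: illustrative threshold, not a recommended value.
    max_denials: int = 3
    audit_log: list = field(default_factory=list)
    denials: Counter = field(default_factory=Counter)
    quarantined: set = field(default_factory=set)

    def authorize(self, agent_id: str, action: str, resource: str) -> bool:
        """Check one action. Assumes agent_id was authenticated upstream."""
        if agent_id in self.quarantined:
            # Containment: a quarantined agent loses even its granted actions.
            allowed, reason = False, "quarantined"
        elif (action, resource) in self.grants.get(agent_id, set()):
            # Least privilege: only an explicit grant allows the action.
            allowed, reason = True, "granted"
        else:
            allowed, reason = False, "no matching grant"
            # Crude anomaly signal: count out-of-scope requests per agent.
            self.denials[agent_id] += 1
            if self.denials[agent_id] >= self.max_denials:
                self.quarantined.add(agent_id)
        # Observability: record every decision, attributed to an identity.
        self.audit_log.append((agent_id, action, resource, allowed, reason))
        return allowed


# Hypothetical agent that may only read invoices.
gate = ActionGate(grants={"billing-agent": {("read", "invoices")}})
before = gate.authorize("billing-agent", "read", "invoices")  # True
for _ in range(3):
    gate.authorize("billing-agent", "delete", "invoices")  # denied each time
after = gate.authorize("billing-agent", "read", "invoices")  # False
```

Removing any one piece shows the gap. Without the audit log, nobody can reconstruct what the agent attempted. Without the quarantine check, a compromised agent keeps probing indefinitely while retaining its legitimate access.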

The three-tier framework accommodates different organizational needs. Start at the Foundation tier, but recognize that its floor has been raised in response to AI-accelerated offense: short-lived tokens, cryptographically rooted identity, identity-based isolation, and automated first-pass triage are now entry requirements, not aspirations. Progress systematically as deployments scale and risk increases. The tiers provide a roadmap, not a finish line. Threats evolve, and controls must advance with them.
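
To make one of those entry requirements concrete, here is a minimal sketch of a short-lived token bound to one agent and one target service. The function names, the claim layout, the service names, and the five-minute lifetime are assumptions for illustration. It swaps in a shared-secret HMAC to stay self-contained, so it shows expiry and audience binding only, not cryptographically rooted identity.

```python
import base64
import hashlib
import hmac
import json
import secrets
import time
from typing import Optional

# Assumption: an in-process shared secret stands in for a managed signing key.
SIGNING_KEY = secrets.token_bytes(32)
# Assumption: illustrative lifetime, not a recommended value.
TOKEN_TTL_SECONDS = 300


def _sign(payload: str) -> str:
    """Return the hex HMAC-SHA256 tag for an encoded payload."""
    return hmac.new(SIGNING_KEY, payload.encode(), hashlib.sha256).hexdigest()


def issue_token(agent_id: str, audience: str, now: float) -> str:
    """Hypothetical issuer: bind an agent to one service until an expiry time."""
    claims = {"sub": agent_id, "aud": audience, "exp": now + TOKEN_TTL_SECONDS}
    payload = base64.urlsafe_b64encode(json.dumps(claims).encode()).decode()
    return f"{payload}.{_sign(payload)}"


def verify_token(token: str, audience: str, now: float) -> Optional[str]:
    """Hypothetical verifier: return the agent ID, or None if any check fails."""
    payload, _, tag = token.rpartition(".")
    # Check the tag before parsing, using a timing-safe comparison.
    if not hmac.compare_digest(tag.encode(), _sign(payload).encode()):
        return None
    claims = json.loads(base64.urlsafe_b64decode(payload))
    # Reject tokens that are expired or were issued for a different service.
    if now >= claims["exp"] or claims["aud"] != audience:
        return None
    return claims["sub"]


# Hypothetical agent and service names.
issued_at = time.time()
token = issue_token("billing-agent", "invoice-api", issued_at)
fresh = verify_token(token, "invoice-api", issued_at + 60)  # "billing-agent"
expired = verify_token(token, "invoice-api", issued_at + 600)  # None
misused = verify_token(token, "payroll-api", issued_at + 60)  # None
```

A stolen token of this kind works against one service for a few minutes at most. A production deployment would more likely rely on a vetted token library and asymmetric keys, so that services able to verify tokens cannot also mint them.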

For regulated industries, HIPAA, FINRA rules, GDPR, FedRAMP, and the EU AI Act already impose requirements that align with Zero Trust. Compliance deadlines are approaching, and competitive pressure means agent deployments aren't slowing down.

For security leaders: the compliance deadlines are real, the threat landscape is moving, and retrofitting controls after an incident costs more than building them now. The framework in this document gives your team a concrete starting point. The organizations best positioned for this shift will not necessarily be the ones with the most advanced AI. They will be the ones whose fundamentals are strong enough that AI-assisted scanning finds fewer bugs in the first place, and whose agent deployments were architected to assume breach from day one. For broader, org-wide readiness against AI-accelerated offense, check out our blog article, Preparing your security program for AI-accelerated offense.

For architects and engineers: start at Foundation, validate your controls, and advance through the tiers as your deployments scale. Treat the "impossible vs. tedious" test as a standing design review question. The threats will evolve. So should your defenses.