4 min read

Security considerations for autonomous systems

Agentic AI introduces capabilities that existing security models were not designed to address.

What makes agentic systems different

Traditional software executes predefined logic. Agentic AI systems instead carry out multi-step operations with varying degrees of autonomy. This shift introduces several security considerations:

  • Autonomous execution lets agents perform operations without a human initiating or approving each step. An agent researching a topic might search the web, synthesize information, and produce a report without human review. The same efficiency means a manipulated agent can cause harm at machine speed.
  • Tool access allows agents to interact with APIs, databases, file systems, and external services. This includes access through the Model Context Protocol (MCP), which standardizes how agents connect to these resources. A compromised MCP stack can lead to data theft, malicious code execution, and sabotage.
  • Decision-making requires agents to interpret instructions and choose how to accomplish goals. This introduces ambiguity that attackers can exploit. An agent might interpret an instruction that seems benign to humans in a way that produces a very different outcome from the one intended.
  • Context persistence allows agents to maintain memory across sessions. Retaining previous interactions, learned preferences, and accumulated knowledge makes AI assistants more capable. It also creates a new store of data that must be protected.
  • Multi-agent coordination enables agents to communicate with other agents. The trust relationships this creates let attackers compromise one agent and pivot through others, potentially reaching systems the initially compromised agent couldn't access directly.
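
One way to picture the autonomy and tool-access risks above is to ask where a human could still interrupt a manipulated agent. The following is a minimal sketch, assuming a hypothetical `Step` record, illustrative tool names, and an arbitrary step budget; it is not tied to MCP or any real agent framework. Low-impact tools run unattended, while every other tool needs explicit approval.

```python
from dataclasses import dataclass
from typing import Callable, Iterable


@dataclass(frozen=True)
class Step:
    """One tool call proposed by the agent (hypothetical structure)."""
    tool: str
    argument: str


# Assumption: these tool names and the budget are illustrative only.
AUTO_APPROVED = {"web_search", "read_file"}
MAX_STEPS = 5


def run_plan(
    plan: Iterable[Step],
    execute: Callable[[Step], None],
    approve: Callable[[Step], bool],
) -> list[str]:
    """Run steps in order and return an audit log of what happened."""
    log: list[str] = []
    for count, step in enumerate(plan, start=1):
        # Cap how many steps a single run may execute.
        if count > MAX_STEPS:
            log.append("halted: step budget exhausted")
            break
        # Any tool not on the allowlist requires a human decision.
        if step.tool not in AUTO_APPROVED and not approve(step):
            log.append(f"denied: {step.tool}")
            break
        execute(step)
        log.append(f"ran: {step.tool}")
    return log


plan = [
    Step("web_search", "zero trust guidance"),
    Step("send_email", "report to an external address"),
]
executed: list[Step] = []
# The lambda stands in for a reviewer who rejects the request.
audit = run_plan(plan, execute=executed.append, approve=lambda step: False)
print(audit)  # ['ran: web_search', 'denied: send_email']
```

The sketch stops the whole run on a denial rather than skipping the step, on the assumption that later steps may depend on the rejected one.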

Agentic security concepts

Extending cybersecurity to agentic systems requires some new terminology.

Blast radius

Blast radius measures the potential damage if something goes wrong. An agent with read-only access to a single database has a small blast radius; an agent with administrative access to cloud infrastructure has an enormous one. Security investment should match this exposure, and the "design for breach" posture means assuming that every agent's blast radius will be tested at some point.
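
Because a compromised agent can pivot through the agents that trust it, its blast radius can exceed its own permissions. A rough way to estimate this is a breadth-first search over trust relationships. In this sketch the agent names, permissions, delegation links, and severity weights are all hypothetical, and the weighted sum is one possible scoring choice rather than a standard metric.

```python
from collections import deque

# Assumption: hypothetical agents and their "resource:level" permissions.
DIRECT_ACCESS = {
    "summarizer": {"mailbox:read"},
    "scheduler": {"calendar:write"},
    "ops": {"cloud:admin"},
    "reporter": {"sales_db:read"},
}
# Assumption: an edge A -> B means B acts on requests from A.
DELEGATES_TO = {"summarizer": {"scheduler"}, "scheduler": {"ops"}}
# Assumption: arbitrary severity weights per access level.
WEIGHTS = {"read": 1, "write": 5, "admin": 25}


def reachable_permissions(agent: str) -> set[str]:
    """Collect permissions held by the agent or any agent it can reach."""
    seen = {agent}
    queue = deque([agent])
    permissions: set[str] = set()
    while queue:
        current = queue.popleft()
        permissions |= DIRECT_ACCESS.get(current, set())
        for peer in DELEGATES_TO.get(current, set()):
            if peer not in seen:  # Skip visited agents so cycles terminate.
                seen.add(peer)
                queue.append(peer)
    return permissions


def blast_radius(agent: str) -> int:
    """Sum the severity weights of all reachable permissions."""
    return sum(WEIGHTS[p.split(":")[1]] for p in reachable_permissions(agent))


print(blast_radius("reporter"))    # 1
print(blast_radius("summarizer"))  # 31
```

Both agents hold a single read permission directly, yet the summarizer scores far higher because its delegation chain ends at an agent with administrative cloud access.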

Least agency

Least agency, a term coined by OWASP, extends least privilege to agentic applications. Where least privilege constrains what users and systems can access, least agency goes further, restricting what each agent tool can do, how often, and where. In practice, a database tool gets read-only queries, an email summarizer gets no send or delete rights, and an API integration gets only the create, read, update, and delete (CRUD) operations it needs.
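
The three limits (what, how often, and where) can be sketched as a per-tool policy checked before every call. The `ToolPolicy` class, its field names, and the email summarizer's limits are assumptions made for illustration, not an OWASP-defined interface, and the sliding-window rate limit is just one way to express "how often."

```python
import time
from collections import deque
from dataclasses import dataclass, field
from typing import Callable


@dataclass
class ToolPolicy:
    """Hypothetical default-deny policy for a single agent tool."""
    operations: frozenset[str]  # What the tool may do.
    targets: frozenset[str]     # Where it may do it.
    max_calls: int              # How often: allowed calls per window.
    window_seconds: float
    clock: Callable[[], float] = time.monotonic
    _calls: deque[float] = field(default_factory=deque, init=False, repr=False)

    def authorize(self, operation: str, target: str) -> bool:
        """Return True and record the call only if all three limits pass."""
        if operation not in self.operations or target not in self.targets:
            return False
        now = self.clock()
        # Discard timestamps that have aged out of the sliding window.
        while self._calls and now - self._calls[0] >= self.window_seconds:
            self._calls.popleft()
        if len(self._calls) >= self.max_calls:
            return False
        self._calls.append(now)
        return True


# Assumption: illustrative limits for an email summarizer.
summarizer = ToolPolicy(
    operations=frozenset({"read"}),
    targets=frozenset({"inbox"}),
    max_calls=2,
    window_seconds=60.0,
)
print(summarizer.authorize("read", "inbox"))    # True
print(summarizer.authorize("send", "inbox"))    # False: operation not allowed
print(summarizer.authorize("read", "archive"))  # False: target not allowed
```

The check is meant to run outside the model, so that a manipulated prompt cannot talk its way past it.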

Regulated industries and compliance requirements

Healthcare, finance, government, and other regulated sectors face specific requirements that agentic AI deployments must also meet. Zero Trust aligns with and strengthens existing regulations, and the bodies that oversee them will likely integrate Zero Trust into their requirements.

The United States, United Kingdom, and Australian governments have already published Zero Trust guidance, with the US requiring all federal agencies to adopt Zero Trust by 2027.

Government Zero Trust guidance by country

Country           Office                Guidance
Australia         homeaffairs.gov.au    Guiding principles of Zero Trust
United Kingdom    NCSC.gov.uk           Introduction to Zero Trust
United States     CISA.gov              Zero Trust Maturity Model
United States     NSA.gov               Zero-Trust Implementation Guides (ZIGs)
United States     NIST.gov              SP 800-207