The principles behind Zero Trust

Zero Trust has roots stretching back to 1994, when Stephen Paul Marsh first formalized the concept in his doctoral thesis at the University of Stirling. The idea gained real momentum after high-profile breaches exposed the limits of perimeter-based security, pushing the industry to rethink its foundational assumptions.

That shift produced concrete guidance: NIST published SP 800-207, Zero Trust Architecture, in 2020, and the National Security Agency (NSA) followed with its Zero Trust Implementation Guides (ZIGs) in 2026. Together, these frameworks codify a set of principles that redefine how organizations approach security.

Zero Trust replaces perimeter-based security with a simple premise: trust nothing, verify everything, assume breach has already occurred.

Three principles define the framework:

Never trust and always verify: Every access request undergoes authentication and authorization regardless of origin. A request from inside the corporate network receives the same scrutiny as one from an external IP address.

Assume breach: Design systems on the expectation that compromise will occur. Rather than focusing only on preventing intrusion, limit the damage an attacker can cause once inside. Segment by identity, implement fine-grained access controls, and ensure that compromising one system doesn't grant access to others.

Least privilege: Grant only the minimum access necessary for a specific task. A database administrator doesn't need access to the email server. By constraining what each identity can access, organizations contain the blast radius of any single compromise.
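
The three principles can be sketched as a single access decision. This is a minimal illustration under stated assumptions, not a reference design: the identities, secrets, resource names, IP addresses, and the authorize and blast_radius functions are all hypothetical, and in-memory shared secrets stand in for a real identity provider.

```python
import hmac
from dataclasses import dataclass

# Assumption: hypothetical shared secrets standing in for an identity provider.
CREDENTIALS = {"db-admin": "secret-db", "mail-admin": "secret-mail"}

# Assumption: hypothetical least-privilege grants as (resource, action) pairs.
GRANTS = {
    "db-admin": {("orders-db", "read"), ("orders-db", "write")},
    "mail-admin": {("mail-server", "admin")},
}


@dataclass(frozen=True)
class Request:
    identity: str
    credential: str
    resource: str
    action: str
    source_ip: str  # Carried with the request, but never used to grant access.


def authorize(req: Request) -> bool:
    """Authenticate, then authorize, on every request."""
    expected = CREDENTIALS.get(req.identity)
    if expected is None:
        return False
    # Always verify: constant-time comparison of the presented credential.
    if not hmac.compare_digest(expected.encode(), req.credential.encode()):
        return False
    # Least privilege: anything not explicitly granted is denied.
    return (req.resource, req.action) in GRANTS.get(req.identity, set())


def blast_radius(identity: str) -> set:
    """Assume breach: resources reachable if this identity is compromised."""
    return {resource for resource, _ in GRANTS.get(identity, set())}


# An internal address earns nothing without a valid credential.
print(authorize(Request("db-admin", "wrong", "orders-db", "read", "10.0.0.5")))  # False
# A valid credential does not reach resources outside its grants.
print(authorize(Request("db-admin", "secret-db", "mail-server", "admin", "10.0.0.5")))  # False
# A valid, in-scope request succeeds from an external address.
print(authorize(Request("db-admin", "secret-db", "orders-db", "read", "203.0.113.7")))  # True
print(blast_radius("db-admin"))  # {'orders-db'}
```

The source address never enters the decision, and the default outcome is denial. Because every grant is explicit, the damage from a stolen credential can be read directly from the grant table.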

A design test: impossible, not tedious

When you evaluate any control in this document, ask a single question: does this make the attack impossible, or just tedious? Some mitigations derive their value from friction rather than a hard barrier, including extra pivot hops, rate limits, non-standard ports, and SMS-based MFA. These degrade significantly against an adversary that can grind through tedious steps at scale, and agentic attackers have effectively unlimited patience and near-zero per-attempt cost.
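
A rough calculation shows how a rate limit erodes at scale. The numbers are illustrative assumptions, not measurements: a six-digit code drawn independently for each attempt, a limit of 5 attempts per hour per account, 24 hours of guessing, and 10,000 target accounts. The success_probability function is a hypothetical name for the chance of at least one correct guess, 1 - (1 - 1/N)^n for n attempts against N possible values.

```python
import math


def success_probability(keyspace: int, attempts: int) -> float:
    """Chance of at least one hit in independent uniform guesses."""
    # Equivalent to 1 - (1 - 1/keyspace) ** attempts, but accurate for tiny values.
    return -math.expm1(attempts * math.log1p(-1 / keyspace))


# Assumptions: hypothetical rate limit, duration, and number of target accounts.
per_account = 5 * 24               # attempts allowed per account in one day
total = per_account * 10_000       # attempts spread across all accounts

print(f"{success_probability(10**6, per_account):.5f}")  # 0.00012
print(f"{success_probability(10**6, total):.2f}")        # 0.70
print(f"{success_probability(2**128, total):.1e}")       # 3.5e-33
```

Under these assumptions the limit looks strong for one account, yet an attacker who only needs some account succeeds about 70% of the time in a day. The same effort against a random 128-bit secret has a negligible chance, with or without throttling.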

The controls that survive this test share a pattern: each one imposes a barrier that repeated effort cannot wear down. Examples include hardware-bound credentials, expiring tokens, cryptographic identity, and network paths that do not exist rather than paths that are merely inconvenient. This test informs every tier recommendation in this document. When in doubt, prefer a control that removes a capability over a control that throttles it.
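
An expiring token is the simplest of these controls to sketch. The example below assumes an HMAC-SHA256 signature, a five-minute lifetime, and a token format invented for illustration; the issue and verify functions and the claim names are hypothetical, and a real system would use an established token standard and library.

```python
import base64
import hashlib
import hmac
import json
import secrets

# Assumption: one signing key shared by the issuer and the verifier.
SIGNING_KEY = secrets.token_bytes(32)
TTL_SECONDS = 300  # Assumption: five-minute lifetime.


def _sign(payload: str) -> str:
    return hmac.new(SIGNING_KEY, payload.encode(), hashlib.sha256).hexdigest()


def issue(identity: str, audience: str, now: int) -> str:
    """Create a token bound to one resource and one expiry time."""
    claims = {"sub": identity, "aud": audience, "exp": now + TTL_SECONDS}
    payload = base64.urlsafe_b64encode(json.dumps(claims).encode()).decode()
    return f"{payload}.{_sign(payload)}"


def verify(token: str, audience: str, now: int) -> bool:
    """Accept only an unmodified, unexpired token meant for this audience."""
    payload, _, signature = token.rpartition(".")
    # Check the signature before parsing any claim.
    if not hmac.compare_digest(signature.encode(), _sign(payload).encode()):
        return False
    claims = json.loads(base64.urlsafe_b64decode(payload))
    return claims["aud"] == audience and now < claims["exp"]


token = issue("db-admin", "orders-db", now=1000)
print(verify(token, "orders-db", now=1299))    # True
print(verify(token, "orders-db", now=1300))    # False (expired)
print(verify(token, "mail-server", now=1100))  # False (wrong audience)
```

Once the token expires, retrying it accomplishes nothing, and extending the expiry requires the signing key. It is still a bearer token, so a thief can use it until it expires; binding the credential to hardware addresses that remaining gap.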